# demand-letters/ — pre-litigation demand work

This folder holds the work product for every demand letter counsel sends: payment demands, breach/cure notices, cease-and-desist letters, employment separation demands, and preservation demands.

It is kept separate from `matters/` because:

- Not every demand letter rises to a tracked matter. Small-dollar payment demands and routine collections don't need a log row.
- Every demand letter has the same workflow shape (intake → draft → send → checklist), regardless of whether it later becomes a matter.
- When a demand letter does become a matter, the matter's `matter.md` links back here, so the drafting history stays with the letter.

## Layout

```
demand-letters/
├── _README.md                     # this file
└── [slug]/
    ├── intake.md                  # context gathering, strategy, leverage, privilege filters
    ├── draft-v1.docx              # the letter (v2, v3 as iterated)
    └── checklist.md               # post-send checklist — delivery, copies, calendared deadlines, follow-up
```

## Slug conventions

`[type]-[counterparty]-[yyyy-mm]`. Examples:

- `payment-acme-2026-04`
- `ceasedesist-competitor-x-2026-04`
- `breach-supplier-2026-04`
- `separation-smith-2026-04`
- `preservation-vendor-2026-04`
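
The convention can be sketched as a small helper. `make_slug` is a hypothetical name, not part of the plugin. The sketch assumes that counterparty names are lowercased with spaces and punctuation collapsed to hyphens.

```python
import re
from datetime import date


def make_slug(letter_type: str, counterparty: str, when: date) -> str:
    """Hypothetical helper: build [type]-[counterparty]-[yyyy-mm]."""
    # Assumption: each run of non-alphanumeric characters becomes one hyphen.
    party = re.sub(r"[^a-z0-9]+", "-", counterparty.lower()).strip("-")
    if not party:
        raise ValueError("counterparty has no usable characters")
    return f"{letter_type}-{party}-{when:%Y-%m}"


print(make_slug("ceasedesist", "Competitor X", date(2026, 4, 15)))
# ceasedesist-competitor-x-2026-04
```

Two letters of the same type to the same counterparty in the same month produce the same slug, so check whether the folder already exists before creating it.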

## Workflow

1. `/litigation-legal:demand-intake [title]` → runs the adaptive intake, writes `intake.md`
2. `/litigation-legal:demand-draft [slug]` → runs the FRE 408 (Federal Rule of Evidence 408) / privilege / waiver checklist, drafts the `.docx`, writes the post-send `checklist.md`, offers to create a matter
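
Each step leaves a file behind, so a letter's position in the workflow can be roughly inferred from its folder. A minimal sketch, assuming a file's presence means its step finished; `next_step` is a hypothetical helper, not a plugin command.

```python
from pathlib import Path


def next_step(folder: Path) -> str:
    """Hypothetical helper: suggest the next action for a demand-letter folder."""
    # Assumption: a file's presence means the step that writes it finished.
    if not (folder / "intake.md").is_file():
        return "/litigation-legal:demand-intake [title]"
    if not any(folder.glob("draft-v*.docx")):
        # The folder name is the slug that demand-draft expects.
        return f"/litigation-legal:demand-draft {folder.name}"
    return "send the letter, then work through checklist.md"


print(next_step(Path("demand-letters/payment-acme-2026-04")))
```

File names alone cannot show whether a draft was actually sent, so the last branch is a reminder rather than a status.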

## Relationship to matters

After a demand letter is drafted, `demand-draft` assesses materiality (using the heuristic in the house `~/.claude/plugins/config/claude-for-legal/litigation-legal/CLAUDE.md`) and offers to create a matter. If the offer is accepted, a matter row goes into `matters/_log.yaml` with `source: demand-letter`, and `matters/[matter-slug]/matter.md` links back to the demand letter's folder.

Immaterial demands stay here only. They are still a work-product record, just not portfolio-tracked.
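
The two records created when a letter becomes a matter can be sketched as follows. Only `source: demand-letter` comes from this README. The link wording and the `promote_to_matter` name are hypothetical. `matters/` and `demand-letters/` are sibling folders.

```python
from typing import Optional


def promote_to_matter(
    letter_slug: str, accepted: bool
) -> Optional[tuple[dict[str, str], str]]:
    """Hypothetical helper: return (log row, back-link), or None if declined."""
    if not accepted:
        return None  # the letter stays in demand-letters/ only
    row = {
        "source": "demand-letter",  # the field this README specifies
    }
    # Sibling folders, so matters/[matter-slug]/matter.md climbs two levels.
    backlink = f"[Demand letter](../../demand-letters/{letter_slug}/)"
    return row, backlink


row, backlink = promote_to_matter("payment-acme-2026-04", True)
print(backlink)
# [Demand letter](../../demand-letters/payment-acme-2026-04/)
```

The matter stores a pointer rather than a copy, which keeps a single set of drafts in the letter's folder.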

## Corrections and versions

Never overwrite a sent draft. If a letter was sent and needs revision (e.g., a supplemental demand), start the next version: `draft-v2.docx` after `draft-v1.docx`, and so on. The version history is itself a useful record.
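
One way to enforce the rule, assuming every draft follows the `draft-vN.docx` pattern. `save_new_draft` is a hypothetical helper, not how `demand-draft` necessarily does it.

```python
import re
from pathlib import Path

# Assumption: all drafts are named draft-v<number>.docx.
DRAFT_RE = re.compile(r"draft-v(\d+)\.docx")


def save_new_draft(folder: Path, content: bytes) -> Path:
    """Hypothetical helper: write content as the next unused draft version."""
    # Compare versions as integers so v10 ranks above v9.
    versions = [
        int(match.group(1))
        for entry in folder.iterdir()
        if (match := DRAFT_RE.fullmatch(entry.name))
    ]
    path = folder / f"draft-v{max(versions, default=0) + 1}.docx"
    # Mode "x" raises FileExistsError instead of replacing an existing file.
    with path.open("xb") as handle:
        handle.write(content)
    return path
```

An empty folder gets `draft-v1.docx`; a folder whose highest draft is `draft-v2.docx` gets `draft-v3.docx`. Earlier versions are never opened for writing.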
